Code of conduct

San Francisco · London · Tokyo

All attendees, speakers, sponsors, and volunteers at Code with Claude ("Conference") must agree to abide by this Code of Conduct, which Anthropic will enforce throughout the Conference. We expect everyone to work together to help ensure a safe, inclusive, and productive environment for all participants.

Need help? Contact the Conference team at codewithclaude@regsvc.com or find a member of Conference staff at the registration desk. We’re here to help.

Our Commitment

Code with Claude is dedicated to providing a harassment-free and inclusive experience for everyone, regardless of gender, gender identity or expression; age; sexual orientation; disability or accessibility needs; physical appearance or body size; race, ethnicity, or national origin; native language; religion or lack thereof; technology choices or professional background; career stage or level of experience; or any other personal characteristic.

We do not tolerate harassment in any form. Sexual language and imagery is not appropriate for any Conference context, including talks, workshops, social events, and online channels associated with the Conference.

Unacceptable Behavior

The following behaviors are considered unacceptable at Code with Claude:

  • Offensive verbal or written comments related to any of the characteristics listed above
  • Lewd, sexually explicit, or obscene language, gestures, or imagery in public spaces
  • Deliberate intimidation, stalking, or following
  • Harassing photography or recording of any attendee without consent
  • Sustained disruption of sessions, workshops, or other Conference activities
  • Unwelcome physical contact or unwelcome sexual attention of any kind
  • Clothing or behavior that is provocative, offensive, or unsuitable for a professional environment
  • Destruction or vandalization of personal property, venue property, or Conference materials
  • Possession of any illegal substance
  • Possession of open alcohol containers outside designated areas, or being excessively intoxicated
  • Smoking or vaping in areas not designated for that purpose
  • Any unlawful act or behavior that violates venue rules or instructions from Conference staff
  • Unauthorized photography, recording, or streaming of sessions marked as confidential

Expected Behavior

  • All Conference participants are expected to:
  • Treat all participants with respect and consideration, refraining from discriminatory or otherwise inappropriate behavior and speech
  • Be mindful of your surroundings and your fellow participants; alert Conference staff if you notice a dangerous situation or if you or someone else is in distress
  • Comply with all requests from Conference staff and venue personnel
  • Respect the intellectual property and confidentiality designations of all sessions and materials

Reporting

If someone makes you or anyone else feel unsafe or unwelcome, please report it to a member of the Conference staff as soon as possible. Staff are available at the registration desk at the main entrance throughout the Conference.

If you experience or witness a life-threatening emergency, contact local authorities immediately:

  • United States (San Francisco): 911
  • United Kingdom (London): 999
  • Japan (Tokyo): 110 (police) / 119 (ambulance and fire)

Code of Conduct violations reduce the value and safety of the Conference for everyone. You can make a report personally or anonymously.

If you witness a violation and feel comfortable doing so, you may let the person know that their behavior is inappropriate and ask them to stop. If the behavior continues, or if you are uncomfortable speaking directly:

  • Contact Conference staff as soon as possible, in person at the registration desk or by email at codewithclaude@regsvc.com
  • A staff member will immediately address the issue and take appropriate further action

When taking a personal report, our staff will ensure you are safe and cannot be overheard. We may involve other Conference staff to ensure your report is handled properly. Once you are safe, we will ask you to tell us what happened. We will handle your report as respectfully as possible. You are welcome to bring someone with you for support. You will not be asked to confront anyone, and we will not disclose your identity to the individual involved or to other attendees.

Our team can assist you to:

  • Contact venue security, local law enforcement, or local support services
  • Provide an escort or other assistance to help you feel safe for the remainder of the Conference
  • We value your presence and appreciate your attendance at Code with Claude.

Sponsor Obligations

Sponsors are subject to this Code of Conduct. In particular, sponsors and their staff must not use sexualized images, activities, or other material at any Conference-associated booth, session, or event. Sponsor representatives are expected to conduct themselves professionally at all times consistent with this Code of Conduct.

Anthropic Staff Obligations

Anthropic event organizers and staff will not use sexualized clothing, uniforms, or costumes, or otherwise create a sexualized environment. Anthropic staff are held to the same standard as all other Conference participants under this Code of Conduct.

Enforcement

Anyone asked to stop any harassing behavior or Code of Conduct violation must do so immediately. If a participant engages in unacceptable behavior, Conference organizers may take any action they deem appropriate, up to and including a formal warning, removal from the Conference without refund, or notification of and engagement with local law enforcement.

Anthropic reserves the right to remove any attendee from the Conference for violations of this Code of Conduct or the Conference Terms & Conditions, without refund.

Photography and Recording

By attending the Conference, attendees consent to being photographed, filmed, and/or recorded by Anthropic or its designated representatives for marketing, promotional, and educational purposes, as set out in the Conference Terms & Conditions. Attendees may take photographs of the Conference for personal, non-commercial use only. Photography or recording for commercial purposes requires prior written consent from Anthropic.

Certain sessions will be designated as confidential or no-recording. These sessions will be clearly marked. Attendees must comply with these designations. Harassing photography or recording of any attendee without their consent is strictly prohibited.

Contact

For questions about this Code of Conduct or to report a concern, contact us at codewithclaude@regsvc.com.

This Code of Conduct forms part of the Code with Claude Terms & Conditions. Capitalized terms not defined herein have the meanings given to them in the Terms & Conditions.

Prohibited Items

  • Weapons of any kind, including replicas
  • Firearms or any device designed to launch a projectile
  • Explosives, fireworks, or hazardous materials
  • Stun guns, Tasers, mace, pepper spray, or similar devices
  • Illegal substances or drug-related items
  • Alcohol not purchased or served by the venue
  • Aerosol containers such as spray paint or air horns
  • Laser pointers or laser-equipped devices
  • Signs, banners, flags, handouts, or materials intended for demonstration or distribution
  • Adhesives, including glue or bonding agents
  • Handcuffs, zip ties, chains, or other restraint-type items
  • Megaphones, portable speakers, horns, whistles, or other noise-making devices
  • Drones or unmanned aircraft
  • Bicycles, skateboards, skates, or motorized recreational devices (accessibility mobility devices are permitted)
  • Inflatable items such as balloons or beach balls
  • Clothing or items displaying offensive language or images

Code of conduct · Code w/ Claude 2026