Code with Claude London — May 19, 2026
19 May 2026
London
That's a wrap on London. Watch the recordings and catch everything you missed.
Pick a track and watch the talks, as fresh as the day they were presented.
Showing 9 of 24 recordings

Opening keynote
Angela Jiang, Anthropic; Boris Cherny, Anthropic; Cat Wu, Anthropic; Katelyn Lesse, Anthropic; Lisa Crofoot, Anthropic

What's new in Claude Code
Ralph Ramos, Anthropic

Memory and dreaming for self-learning agents
Ravi Trivedi, Anthropic

Picking the right model
Lucas Smedley, Anthropic

Coding is no longer the constraint: Scaling devex to teams and agents at Spotify
Niklas Gustavsson, Spotify

Designing with Claude: From prompt to production
Dan Cary, Anthropic

Beyond the basics with Claude Code
Daisy Hollman, Anthropic

How to get to production faster with Claude Managed Agents
Michael Cohen, Anthropic; Harrison Stall, Anthropic

From one person to 80: Scaling a hypergrowth engineering org with Claude Code
Gabriel Grinberg, Base44; Yoav Orlev, Base44