Code with Claude London: Extended — May 20, 2026

20 May 2026

London

To meet demand, we added a second event just for independent developers and early-stage founders, featuring founder stories, builder deep-dives, and laptops-open workshops from our Applied AI team. Code with Claude is where you hear what's new. Extended is where you see it in the wild.

In-person applications are now closed. Applicants will be notified of their status in early April.

Founder stage

When anyone can build, the founder's edge is knowing what to build and sticking with it. Sit in with founders and technical leaders from startups built on Claude as they walk through the bets they made, the road from prototype to first revenue, and the judgement calls along the way.

Builder stage

You don't need a CS degree or an engineering team to ship real software anymore. You need a problem you understand and the will to solve it. We’ll see working demos, real code, and the techniques behind each.

Workshops

Join the same hands-on sessions Anthropic uses to train its own technical staff, adapted for you. Ship your first managed agent, give it memory, write evals that move the score, compose multi-agent systems, then put it all to the test in a live agent battle.

Demos and office hours run all day. Drop by for a demo between sessions. Sign up in advance for office hours. All times in British Summer Time (BST).

08:00AM – 09:30AM
Check-in and breakfast
09:30 – 09:45
Community general session
(Founder stage)
·
Boris Cherny
Anthropic
10:00 – 10:30
Teaching agents to learn from your team
(Founder stage)
·
Petra Donka
Warp
How I used Claude Code to build an AI road appraisal tool
(Builder stage)
·
Philip Kyeyune Kazibwe
Centre for Infrastructure
10:00 – 10:45
How we Claude Code
(Workshop)
·
Arnaud Doko
Anthropic
10:45 – 11:15
Personality goes a long way: Thinking like a writer to make better agents
(Founder stage)
·
Max Tatton-Brown
Orbit / Claude Code Curious
When code is a commodity, what actually matters in product development?
(Builder stage)
·
Jacob Langvad Nilsson
Applied Futures
11:00 – 11:45
Ship your first Managed Agent
(Workshop)
·
Isabella He
Anthropic
12:00 – 12:45
Agents that remember
(Workshop)
·
Kevin Chen
Anthropic
12:00PM – 13:20PM
Lunch
13:00 – 13:45
13:20 – 13:50
I built an entire music tech company with Claude
(Founder stage)
·
Asep Bagja Priandana
Nanas Sound
14:50 – 15:20
Fighting financial crime with Claude Cowork
(Founder stage)
·
Stefano Amorelli
Qonto
15:00 – 15:45
Agent Battle: Mine the most diamonds in 45 minutes
(Workshop)
·
Ben Lehrburger
Anthropic
15:35 – 16:05
Running every layer of two businesses with Claude Code
(Founder stage)
·
Kevin Collins
echofold.ai / fractium.ai
Where code meets court: AI at the legal-technical frontier
(Builder stage)
·
Olly Cobb
Solve Intelligence
15:45PM – 18:00PM
Closing reception

Boris Cherny

Head of Claude Code

Anthropic

Angela Jiang

Head of Product

Claude Platform, Anthropic

Cat Wu

Head of Product

Claude Code, Anthropic

19 May

Demand to attend Code with Claude in person far exceeded our expectations. To give more people access to the event, we added a second day just for independent developers and early-stage founders.

Code with Claude is designed for software developers, engineers, and technical leaders who are building with AI. Whether you're just getting started with Claude or are an experienced builder, you'll find sessions tailored to your level.

Space is limited. Given the demand for in-person attendance at Code with Claude, invitations to Code with Claude: Extended went to existing applicants.

Code with Claude: Extended will not be livestreamed. Sessions will be recorded and made publicly available after the event.

In-person attendance is free.