Build with Claude

You've got an M5Stack Cardputer, a cable, and Claude Code. Tell Claude what to build (a magic 8-ball that answers when you shake it? A pocket weather report? A pixel pet that wiggles while Claude's thinking?), and Claude will write the code and flash it to the device.

Try it out, then come back and make something else.

Instructions

For step-by-step details, see the full README in the GitHub repo.

  1. Download the project files from the GitHub repo. They include the full suite of pre-made projects, the dependencies, and the Claude Code skill.

  2. Plug your Cardputer into your laptop with the USB-C cable.

  3. Open Claude Code and point it at the folder you downloaded.

  4. Follow the on-screen prompts to flash the projects onto your Cardputer.

  5. Explore the projects on your device, then use Claude Code to iterate, extend, or build something new.
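
Want to check steps 1 to 3 before you start flashing? Here's a minimal sketch that looks for the downloaded folder, a plugged-in device, and Claude Code, then opens Claude Code in that folder. It isn't part of the repo: the folder name and helper functions are hypothetical, the device name patterns are typical macOS and Linux ones (Windows uses COM ports instead), and it assumes Claude Code starts with the `claude` command.

```python
import glob
import shutil
import subprocess
from pathlib import Path

# Assumption: hypothetical location; change it to wherever you saved the files.
PROJECT_DIR = Path.home() / "Downloads" / "cardputer-projects"

# Assumption: common USB serial device names on macOS and Linux.
PORT_PATTERNS = ["/dev/cu.usbmodem*", "/dev/ttyACM*"]


def find_ports(patterns=PORT_PATTERNS):
    """Return every path that matches one of the device name patterns."""
    return sorted(path for pattern in patterns for path in glob.glob(pattern))


def preflight(project_dir, patterns=PORT_PATTERNS, cli="claude"):
    """Return a list of setup problems; an empty list means none were found."""
    problems = []
    if not Path(project_dir).is_dir():   # step 1: files downloaded
        problems.append(f"Project folder not found: {project_dir}")
    if not find_ports(patterns):         # step 2: a USB serial device is visible
        problems.append("No USB serial device found. Check the cable.")
    if shutil.which(cli) is None:        # step 3: the command is on PATH
        problems.append(f"Command not found: {cli}")
    return problems


if __name__ == "__main__":
    issues = preflight(PROJECT_DIR)
    if issues:
        print("\n".join(issues))
    else:
        # Assumption: running `claude` here opens Claude Code in this folder.
        subprocess.run(["claude"], cwd=PROJECT_DIR)
```

The device check only shows that some USB serial device is connected, not that it's your Cardputer. The on-screen prompts still handle the flashing.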

Makers Station — Code w/ Claude 2026