San Francisco
Code w/ Claude
Code w/ Claude: Extended
London
Code w/ Claude
Code w/ Claude: Extended
Tokyo
Code w/ Claude
Code w/ Claude: Extended
Watch recordings
Register for the livestream
Register for livestream — Code w/ Claude 2026