Code with Claude San Francisco — May 6, 2026
May 6, 2026
San Francisco, CA
That's a wrap on SF. Watch the recordings and catch everything you missed.
Watch recordings
Pick a track and watch the talks, as fresh as the day they were presented.
Showing 9 of 19 recordings

Opening keynote
Ami Vora, Anthropic; Dianne Penn, Anthropic; Angela Jiang, Anthropic; Katelyn Lesse, Anthropic; Cat Wu, Anthropic; Boris Cherny, Anthropic

What's new in Claude Code
Dickson Tsai, Anthropic

Memory and dreaming for self-learning agents
Mahesh Murag, Anthropic

Caching, harnesses, and advisors: Building on Claude at GitHub scale
Mario Rodriguez, GitHub; Brad Abrams, Anthropic

The expanding toolkit
Lucas Gonzalez, Anthropic

How to get to production faster with Claude Managed Agents
Jess Yan, Anthropic; Lance Martin, Anthropic

A conversation with Dario Amodei & Daniela Amodei
Dario Amodei, Anthropic; Daniela Amodei, Anthropic; Ami Vora, Anthropic

Live coding session with Boris Cherny and Jarred Sumner
Boris Cherny, Anthropic; Jarred Sumner, Anthropic

Building with Claude Managed Agents and Asana AI teammates
Arnab Bose, Asana