Code with Claude: Extended San Francisco — May 7, 2026

May 7, 2026

San Francisco, CA

To meet demand, we added a second event just for independent developers and early-stage founders: founder stories, builder deep-dives, and laptops-open workshops from our Applied AI team. Code with Claude is where you hear what's new. Extended is where you see it in the wild.

Founder stage

When anyone can build, the founder's edge is knowing what to build and sticking with it. Sit in with founders and technical leaders from startups built on Claude as they walk through the bets they made, the road from prototype to first revenue, and the judgment calls along the way.

Builder stage

You don't need a CS degree or an engineering team to ship real software anymore. You need a problem you understand and the will to solve it. You'll see working demos, real code, and the techniques behind each.

Workshops

Join the same hands-on sessions Anthropic uses to train its own technical staff, adapted for you. Ship your first managed agent, give it memory, write evals that move the score, compose multi-agent systems, then put it all to the test in a live agent battle.

Demos and office hours run all day. Drop by for a demo between sessions, and sign up in advance for office hours. All times are in Pacific Time (PT).

08:00AM – 09:00AM
Check-in and breakfast

09:30AM – 09:45AM
Community general session · Boris Cherny, Anthropic

10:00AM – 10:30AM
Morning break

10:00AM – 10:30AM
Do agents dream of data models? · Caitlin Colgrove, Hex
Claude and Sol the trophy tomato · Martin DeVido, AutonCorp

10:00AM – 10:45AM
How we Claude Code (Workshop) · Thariq Shihipar, Anthropic

11:00AM – 11:45AM
Ship your first Managed Agent (Workshop) · Gagan Bhat, Anthropic

11:30AM – 12:00PM
Building AI-native: What three founders bet on and what they'd change · Varun Anand, Clay; Madhav Jha, Emergent; Shain Noor, CFO Silvia (ProCap Financial); Lauren Reeder, Sequoia Capital
Evals for subjective, stateful agents · Yikai Zhu, Descript; Ajay Arasanipalai, Descript

12:00PM – 12:45PM
Agents that remember (Workshop) · Tina Vachovsky, Anthropic

12:30PM – 02:00PM
Lunch

01:00PM – 01:45PM

02:00PM – 02:45PM

02:05PM – 02:35PM

03:00PM – 03:45PM

03:35PM – 04:05PM
Claude & the self-driving company · Nicolai Ouporov, Fleet AI

04:00PM – 06:00PM
Closing reception

Boris Cherny
Head of Claude Code, Anthropic

Angela Jiang
Head of Product, Claude Platform, Anthropic

Cat Wu
Head of Product, Claude Code, Anthropic

May 6

Demand to attend Code with Claude in person far exceeded our expectations. To give more people access to the event, we added a second day just for independent developers and early-stage founders.

Code with Claude is designed for software developers, engineers, and technical leaders who are building with AI. Whether you're just getting started with Claude or are an experienced builder, you'll find sessions tailored to your level.

Space is limited. Given the demand for in-person attendance at Code with Claude, invitations to Code with Claude: Extended went to existing applicants.

Code with Claude: Extended will not be livestreamed. Sessions will be recorded and made publicly available after the event.

In-person attendance is free.