Code with Claude Tokyo — June 10, 2026

10 June 2026

Tokyo

Join us for a day of hands-on workshops, live demos of new capabilities, and conversations with the teams behind Claude.

Research

What today's models can do and where they're headed, from the Anthropic researchers and engineers building them.

Claude Platform

How teams build production-grade agents on the Claude Platform, from the engineers behind it and the companies shipping with it.

Claude Code

How teams run Claude Code at scale: long-horizon tasks, multi-repo work, parallel agents, and the infrastructure around them.

Demos and office hours run all day. Drop by for a demo between sessions, and sign up in advance for office hours. All times are in Japan Standard Time (JST).

A note on language: sessions run primarily in English, with some in Japanese (marked on the agenda). Live simultaneous interpretation is available in both directions throughout the event. Office hours are held in English.

08:00 – 09:00
Check-in and breakfast

09:00 – 10:00
Opening keynote · (Main stage) · Angela Jiang, Anthropic; Cat Wu, Anthropic; Dianne Penn, Anthropic; Katelyn Lesse, Anthropic

10:00 – 10:30
Morning break

10:30 – 11:00
What's new in Claude Code · (Main stage) · Charmaine Lee, Anthropic
Memory and dreaming for self-learning agents · (Breakout stage) · Mahesh Murag, Anthropic

10:30 – 11:15
Picking the right model · (Workshop) · Rodrigo Olivares, Anthropic

11:15 – 11:45
The expanding toolkit · (Breakout stage) · Jake Dejno, Anthropic

11:30 – 12:15
Beyond the basics with Claude Code · (Workshop) · Sosuke Suzuki, Anthropic

12:00 – 12:30
How to get to production faster with Claude Managed Agents · (Main stage) · Jess Yan, Anthropic; Michael Cohen, Anthropic; Yusuke Kaji, Rakuten Group, Inc.
From "AI-assisted" to "AI-delegated": Redesigning the development process to standardize AI across the org · (Breakout stage, presented in Japanese) · Kohei Noguchi, CyberAgent, Inc. / MG-DX Inc.

12:30 – 14:00
Lunch

12:30 – 13:15
Stop babysitting your agents · (Workshop) · Sid Bidasaria, Anthropic

13:30 – 14:15
AI with Claude on AWS: From code to orchestration · (Workshop, presented in Japanese) · Kazuya Iwami, AWS

13:50 – 14:20
Rakuten's AI-nization: Autonomy × empowerment · (Main stage, presented in Japanese) · Yusuke Kaji, Rakuten Group, Inc.
The thinking lever · (Breakout stage) · Donny Greenberg, Anthropic

14:30 – 15:15

14:35 – 15:05
Building an AI-native engineering organization at Mizuho · (Main stage, presented in Japanese) · Kentaro Someya, Mizuho Financial Group, Inc.; Tatsuto Fujii, Mizuho Financial Group, Inc.
Running an AI-native engineering org · (Breakout stage) · Fiona Fung, Anthropic

15:20 – 15:50
The capability curve · (Main stage) · Theo Chu, Anthropic
Rebuilding SaaS for AI: Where the done-for-you experience finally began · (Breakout stage, presented in Japanese) · Ryu Yokoji, freee K.K.

15:30 – 16:15
Build AI agents using Claude in Microsoft Foundry · (Workshop, presented in Japanese) · Madoka Chiyoda, Microsoft; Nobu Tanahashi, Microsoft

16:05 – 16:35
How NRI picks models with business-task benchmarks: A continuous eval loop for enterprise adoption · (Main stage, presented in Japanese) · Yuki Kitamura, Nomura Research Institute, Ltd.
Building with Claude on Google Cloud · (Breakout stage, presented in Japanese) · Ivan Nardini, Google Cloud; Kaz Sato, Google Cloud

16:30 – 17:15
Build a proactive agent workflow with Claude Code · (Workshop) · Ash Prabaker, Anthropic; Christian Ryan, Anthropic

16:50 – 17:20
Getting more out of the Claude Platform · (Main stage) · Brad Abrams, Anthropic; Rod Howarth, Anthropic
Toward human-on-the-loop: How Mercari is transforming our software development into AI-native · (Breakout stage, presented in Japanese) · Yu Nakai, Mercari, Inc.

17:30 – 18:15
The prompting playbook · (Workshop) · Hannah Moran, Anthropic

17:35 – 18:05
The democratization of software development, and the future of the Japanese community · (Main stage, presented in Japanese) · Junichiro Tsuji, Anthropic

18:00 – 20:00
Evening reception

Angela Jiang
Head of Product, Claude Platform, Anthropic

Cat Wu
Head of Product, Claude Code, Anthropic

11 June

Code with Claude is a series of developer events hosted by Anthropic. Join us for a day of hands-on workshops, live demos of new capabilities, and conversations with the teams behind Claude.

Code with Claude is designed for software developers, engineers, and technical leaders who are building with AI. Whether you're just getting started with Claude or are an experienced builder, you'll find sessions tailored to your level.

Space is limited. Applications are now closed, and accepted attendees will be notified by email in early April.

The San Francisco (6 May), London (19 May), and Tokyo (10 June) events will be livestreamed. Register now for access, and we'll send you details closer to the event.

Both in-person attendance and livestream access are free.