Code with Claude Tokyo: Extended — June 11, 2026

11 June 2026

Tokyo

To meet demand, we added a second event just for independent developers and early-stage founders, with founder stories, builder deep-dives, and laptops-open workshops from our Applied AI team. Code with Claude is where you hear what's new. Extended is where you see it in the wild.

Founder stage

When anyone can build, the founder's edge is knowing what to build and sticking with it. Sit in with founders and technical leaders from startups built on Claude as they walk through the bets they made, the road from prototype to first revenue, and the judgement calls along the way.

Builder stage

You don't need a CS degree or an engineering team to ship real software anymore. You need a problem you understand and the will to solve it. We’ll see working demos, real code, and the techniques behind each.

Workshops

Join the same hands-on sessions Anthropic uses to train its own technical staff, adapted for you. Ship your first managed agent, give it memory, write evals that move the score, compose multi-agent systems, then put it all to the test in a live agent battle.

Demos and office hours run all day. Drop by for a demo between sessions. Sign up in advance for office hours. All times in Japan Standard Time (JST).

A note on language. Sessions run primarily in English with some in Japanese (marked on the agenda), and live simultaneous interpretation is available in both directions throughout the event. Office hours are held in English.

08:30 – 09:30
Check-in and breakfast

09:30 – 09:45
Community general session · Founder stage
Boris Cherny (Anthropic)

10:00 – 10:30
Building AI-native across industries with NTT, Mizuho and Mercari · Founder stage
Carlos Donderis (Mercari), Takashi Ebihara (NTT Inc), Tatsuto Fujii (Mizuho Financial Group, Inc.)

What happens when domain experts can finally build · Builder stage
Jason Tangen (University of Queensland)

10:00 – 10:45
How we Claude Code · Workshop
Jason Schwartz (Anthropic)

11:00 – 11:45
Ship your first Managed Agent · Workshop
Koki Yoshida (Anthropic)

11:30 – 12:00
How to integrate Claude into your daily life · Builder stage · presented in Japanese
Yuta Hayashi (Determinant, Inc.)

11:45 – 13:30
Lunch

12:00 – 12:45
Agents that remember · Workshop
Sam Jiang (Anthropic)

13:00 – 13:45

13:15 – 13:45
The last mile is the spec · Founder stage · presented in Japanese
Hitoshi Tsuyuki (Tsukumo Labs Inc.), Sumiki Hori (Tsukumo Labs Inc.)

Same model, three different worlds: Japan, India, Australia · Builder stage
Jason Bigman (Anthropic), Rye Smith (Spruik Co.), Sumeet Doshi (HaemoLink), Yuta Hayashi (Determinant, Inc.)

14:00 – 14:30
Code less, query more with sub-agents and data · Founder stage · presented in Japanese
Kenta Yamamoto (primeNumber Inc.)

14:00 – 14:45

14:45 – 15:15

15:00 – 15:45
Agent Battle: Mine the most diamonds in 45 minutes · Workshop
Liam Plambeck (Anthropic)

15:30 – 16:00
Rewriting Bun in Rust · Founder stage
Jarred Sumner (Anthropic)

15:45 – 18:00
Closing reception

Boris Cherny
Head of Claude Code
Anthropic

Angela Jiang
Head of Product
Claude Platform, Anthropic

Cat Wu
Head of Product
Claude Code, Anthropic

10 June

Demand to attend Code with Claude in person far exceeded our expectations. To give more people access to the event, we added a second day just for independent developers and early-stage founders.

Code with Claude is designed for software developers, engineers, and technical leaders who are building with AI. Whether you're just getting started with Claude or are an experienced builder, you'll find sessions tailored to your level.

Space is limited. Given the demand for in-person attendance at Code with Claude, invitations to Code with Claude: Extended went to existing applicants.

Code with Claude: Extended will not be livestreamed. Sessions will be recorded and made publicly available after the event.

In-person attendance is free.
